---
description: Collaboratively annotate a PDF — propose markup, review together, iterate
argument-hint: "[path-or-url]"
---

> If you need to check which tools are connected, see [CONNECTORS.md](../CONNECTORS.md).

# Annotate PDF

Walk through a document with the user, proposing and applying
annotations section by section. The user reviews each batch in the
live viewer before you continue.

## Workflow (AI-driven default)

1. **Open:** call `display_pdf`, or reuse the existing `viewUUID` if
   the document is already open
2. **Understand:** call `interact` → `get_text` on the first page
   range (≤20 pages) to read the content
3. **Propose:** describe to the user what you plan to annotate:
   > "I'll highlight the termination clause on page 2, add a note
   > 'Review 30-day window' next to it, and stamp page 1 as DRAFT.
   > Sound good?"
4. **Apply:** once the user approves, call `interact` with batched
   commands: `add_annotations` + `get_screenshot` of each affected page
5. **Review:** show the screenshot and ask whether anything should
   change
6. **Iterate:** move to the next section and repeat from step 3,
   reading the next page range first if needed
7. **Finish:** remind the user that they can download the annotated
   PDF from the viewer toolbar
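
Steps 2 and 4 can be sketched as plain payload construction, using the
sample proposal from step 3. The command names and `viewUUID` come
from this document. Both helper functions are hypothetical, and the
annotation ids and coordinates are sample values.

```python
MAX_PAGES_PER_READ = 20  # limit from step 2


def page_ranges(total_pages, size=MAX_PAGES_PER_READ):
    """Hypothetical helper: inclusive 1-based ranges of at most `size` pages."""
    return [
        (start, min(start + size - 1, total_pages))
        for start in range(1, total_pages + 1, size)
    ]


def build_apply_call(view_uuid, highlights, annotations):
    """Hypothetical helper: one batched payload for step 4."""
    # Text highlights first, one command each.
    commands = [{"action": "highlight_text", **h} for h in highlights]
    # All remaining annotations go in a single command.
    commands.append({"action": "add_annotations", "annotations": annotations})
    # Finish with one screenshot per affected page, in page order.
    pages = sorted({item["page"] for item in highlights + annotations})
    commands += [{"action": "get_screenshot", "page": p} for p in pages]
    return {"viewUUID": view_uuid, "commands": commands}


ranges = page_ranges(45)  # [(1, 20), (21, 40), (41, 45)]
call = build_apply_call(
    "example-view-uuid",  # placeholder, not a real viewUUID
    highlights=[{"page": 2, "query": "termination"}],
    annotations=[
        {"id": "note1", "type": "note", "page": 2, "x": 400, "y": 300,
         "content": "Review 30-day window"},
        {"id": "stamp1", "type": "stamp", "page": 1, "x": 400, "y": 50,
         "label": "DRAFT"},
    ],
)
```

Because the proposal touches pages 1 and 2, the batch ends with two
screenshots, one for each page the user needs to review.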

## Manual mode

If the user gives explicit instructions ("highlight paragraph 3",
"stamp CONFIDENTIAL on every page"), skip the proposal step and
apply the annotations directly. Still confirm the result with a
screenshot.
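
As a minimal sketch, "stamp CONFIDENTIAL on every page" could expand
to one stamp per page plus a confirming screenshot. The helper
`stamp_every_page` is hypothetical, the ids and coordinates are sample
values, and the sketch screenshots only page 1.

```python
def stamp_every_page(view_uuid, label, total_pages):
    """Hypothetical helper: one batched payload."""
    # One stamp per 1-based page number, at the same sample position.
    stamps = [
        {"id": f"stamp{page}", "type": "stamp", "page": page,
         "x": 400, "y": 50, "label": label}
        for page in range(1, total_pages + 1)
    ]
    return {
        "viewUUID": view_uuid,
        "commands": [
            {"action": "add_annotations", "annotations": stamps},
            # Confirm with a screenshot of page 1.
            {"action": "get_screenshot", "page": 1},
        ],
    }


# "example-view-uuid" is a placeholder, not a real viewUUID.
call = stamp_every_page("example-view-uuid", "CONFIDENTIAL", total_pages=3)
```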

## Annotation types available

- **Text markup:** `highlight_text` (preferred; locates the text
  automatically), highlight, underline, strikethrough
- **Comments:** note (sticky), freetext (visible on page)
- **Shapes:** rectangle, circle, line
- **Stamps:** any label, such as APPROVED, DRAFT, CONFIDENTIAL, or
  REVIEWED
- **Images:** signatures, initials, logos (see `/pdf-viewer:sign`)
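
One way to catch a mistyped annotation type before sending a batch is
to check it against the categories listed here. Each annotation
carries a `type` field, and `highlight_text` is sent as its own
command. The table and the helper `unknown_types` are hypothetical,
and the ids and coordinates are sample values.

```python
# Categories from the list.
ANNOTATION_TYPES = {
    "text markup": {"highlight", "underline", "strikethrough"},
    "comments": {"note", "freetext"},
    "shapes": {"rectangle", "circle", "line"},
    "stamps": {"stamp"},
    "images": {"image"},
}
KNOWN_TYPES = set().union(*ANNOTATION_TYPES.values())


def unknown_types(annotations):
    """Hypothetical helper: sorted `type` values missing from the table."""
    return sorted({a["type"] for a in annotations} - KNOWN_TYPES)


planned = [
    {"id": "text1", "type": "freetext", "page": 1, "x": 72, "y": 200,
     "content": "See section 4"},
    {"id": "stamp1", "type": "stamp", "page": 1, "x": 400, "y": 50,
     "label": "REVIEWED"},
    {"id": "arrow1", "type": "arrow", "page": 2},  # deliberately not a listed type
]
problems = unknown_types(planned)  # ["arrow"]
```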

## Tips

- Prefer `highlight_text` over manual `rects` for text, since it finds
  the coordinates automatically
- Batch related annotations in one `interact` call
- End each batch with `get_screenshot` so the user sees the result
- Keep proposals small (3–5 annotations per batch) so review is easy
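
A rough sketch of the batch-size tip: split the planned annotations
into near-equal groups instead of fixed chunks of five. The helper
`split_batches` and the even-split strategy are assumptions for
illustration, not part of the viewer's tools.

```python
import math


def split_batches(items, max_size=5):
    """Hypothetical helper: near-equal batches of at most `max_size` items."""
    if not items:
        return []
    count = math.ceil(len(items) / max_size)  # fewest batches that fit
    base, extra = divmod(len(items), count)
    batches, start = [], 0
    for i in range(count):
        # The first `extra` batches each take one leftover item.
        size = base + (1 if i < extra else 0)
        batches.append(items[start:start + size])
        start += size
    return batches


planned = [f"annotation-{n}" for n in range(11)]  # placeholder items
sizes = [len(batch) for batch in split_batches(planned)]  # [4, 4, 3]
```

Fixed chunks of five would split 11 annotations into 5, 5, and 1. The
even split keeps every batch within 3–5 whenever at least three
annotations are planned.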
