---
description: Fill PDF form fields interactively with live visual feedback
argument-hint: "[path-or-url]"
---

> If you need to check which tools are connected, see [CONNECTORS.md](../CONNECTORS.md).

# Fill Form

Help the user complete a fillable PDF form in the live viewer. Unlike
programmatic form tools, the viewer gives the user **direct visual
feedback** on every field as it is filled, and lets them undo or edit
values in place.

## Why use this instead of programmatic form filling

- **Visual confirmation** — the user sees each value land in the right
  box, not just a success message
- **Unnamed/unlabeled fields** — many real-world PDFs have fields with
  machine names like `Text1`, `Field_7`, or no name at all. The label
  ("Date of Birth", "SSN") is printed **next to** the field on the
  rendered page, not in the field metadata. Use `get_screenshot` to
  see what each field actually is, then fill by name.
- **Easy correction** — the user can edit or clear any field directly
  in the viewer, or ask you to call `fill_form` again with new values
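
One way to decide whether a field name is too cryptic to trust is a
simple pattern check. This is a minimal sketch, not part of the viewer:
the `needs_screenshot` helper and its regex are hypothetical, and the
pattern only covers names shaped like `Text1`, `Field_7`, or `f1_1`.

```python
import re
from typing import Optional

# Hypothetical heuristic: a generic prefix, an optional underscore,
# then a digit followed by any mix of digits and underscores.
CRYPTIC_NAME = re.compile(r"(text|field|f|c)_?\d[\d_]*", re.IGNORECASE)


def needs_screenshot(name: Optional[str]) -> bool:
    """Return True when the name alone does not say what the field is."""
    if name is None or not name.strip():
        return True  # no name at all: only the rendered page can tell
    return CRYPTIC_NAME.fullmatch(name.strip()) is not None


print(needs_screenshot("Field_7"))      # True
print(needs_screenshot("DateOfBirth"))  # False
```

A `False` result only means the name does not match this pattern; when
in doubt, take the screenshot anyway.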

## Two approaches

### User-driven (simple, well-labeled forms)

Call `display_pdf` with `elicit_form_inputs: true`. The server detects
form fields and prompts the user to enter values **before** the viewer
opens. The filled PDF is then displayed.
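
As a rough sketch, the arguments for this call might be assembled like
this. `display_pdf` takes `url` (a local file path or HTTPS URL) and
`elicit_form_inputs`; the `display_pdf_args` helper and the file path
are only for illustration.

```python
import json


def display_pdf_args(source: str, user_driven: bool) -> dict:
    """Hypothetical helper that builds the display_pdf argument object."""
    args = {"url": source}  # local file path or HTTPS URL
    if user_driven:
        # Ask the server to prompt for values before the viewer opens.
        args["elicit_form_inputs"] = True
    return args


# Hypothetical file path, used only for illustration.
print(json.dumps(display_pdf_args("forms/simple.pdf", user_driven=True)))
# {"url": "forms/simple.pdf", "elicit_form_inputs": true}
```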

### AI-assisted (complex forms, unnamed fields, or when you have context)

1. Call `display_pdf` without `elicit_form_inputs` and inspect the
   returned `formFields` (name, type, page, bounding box)
2. If field names are cryptic (`Text1`, `Field_7`), use `interact` →
   `get_screenshot` on each page that has fields. Read the visual
   label next to each bounding box to identify the field.
3. For each field, either:
   - Infer the value from conversation context (name, date, email)
   - Ask the user, describing the field by its **visual** label
     ("the 'Date of Birth' box on page 1")
4. `interact` → `fill_form` with `fields: [{name, value}, ...]`
5. `interact` → `get_screenshot` of each filled page
6. Show the user the screenshots and ask them to confirm or edit the values
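
Steps 3 to 5 can be sketched as a small planning function that splits
fields into values to fill, questions to ask, and pages to screenshot
afterwards. The `plan_fill` helper, the `labels` and `known` dicts, the
exact `name`/`page` keys on each `formFields` entry, and all sample
values are assumptions; only the `{name, value}` shape comes from step 4.

```python
def plan_fill(form_fields: list, labels: dict, known: dict) -> tuple:
    """Hypothetical helper: return (fields, questions, pages)."""
    fields, questions, pages = [], [], set()
    for field in form_fields:
        # ASSUMPTION: each entry exposes "name" and "page" keys.
        name, page = field["name"], field["page"]
        # Prefer the visual label read from the screenshot, else the raw name.
        label = labels.get(name, name)
        if label in known:
            # Value inferred from context: goes into the fill_form payload.
            fields.append({"name": name, "value": known[label]})
            pages.add(page)  # screenshot this page after filling
        else:
            # Unknown value: describe the field by its visual label.
            questions.append(f"the '{label}' box on page {page}")
    return fields, questions, sorted(pages)


# Hypothetical sample data.
form_fields = [{"name": "Text1", "page": 1}, {"name": "Field_7", "page": 1}]
labels = {"Text1": "Name", "Field_7": "Date of Birth"}
known = {"Name": "Jane Doe"}

fields, questions, pages = plan_fill(form_fields, labels, known)
print(fields)     # [{'name': 'Text1', 'value': 'Jane Doe'}]
print(questions)  # ["the 'Date of Birth' box on page 1"]
print(pages)      # [1]
```

Note that the payload carries the machine name, while the question to
the user carries the visual label.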

## Example

> **User:** Help me fill out this W-9
>
> *You:* `display_pdf` → formFields: `f1_1`, `f1_2`, `f1_3`, `c1_1`, ...
> (cryptic names)
>
> *You:* `interact` → `get_screenshot` page 1 → see `f1_1` is next to
> "Name", `f1_2` is "Business name", `c1_1` is the "Individual" checkbox
>
> *You:* "I can see Name, Business name, Address, TIN, and tax
> classification checkboxes. I'll fill Name and Date from what I
> know — what's your TIN and business address?"
>
> *After answers:* `interact` → `fill_form` + `get_screenshot`
>
> *You:* "Here's the filled form [screenshot]. The signature line is
> still blank — want to add your signature with `/pdf-viewer:sign`?"

## Notes

- Signature fields are usually separate — fill text first, then hand
  off to `/pdf-viewer:sign` for the image
- Checkbox/radio values are `true`/`false` or the option string
- The user can always drag & edit fields directly in the viewer
