---
description: Open a PDF in the interactive viewer
argument-hint: "[path-or-url]"
---

> If you need to check which tools are connected, see [CONNECTORS.md](../CONNECTORS.md).

# Open PDF

Display a PDF document in the live viewer. Use this command when the
user wants to **see** a document, not just extract its text.

## Instructions

1. If the user provides a URL or file path, call `display_pdf` with it.
2. If no URL or path is given, call `list_pdfs` first to show the
   available documents.
3. After displaying the PDF, offer next steps based on the document type:
   - **Contract / report** → "Want me to highlight key sections or add
     review notes?"
   - **Form** → "This has fillable fields — shall I help you fill it?"
   - **Academic paper** → "Shall I walk through and annotate the key
     findings?"
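
The steps above can be sketched as two small lookups: one picks the first
tool to call, the other picks the follow-up offer. This is a minimal
sketch of the decision logic only. The helpers `first_tool` and
`follow_up`, the `FOLLOW_UPS` table, and its lowercase type labels are
hypothetical; only the tool names `display_pdf` and `list_pdfs` come from
the instructions.

```python
from typing import Optional

# Hypothetical table: document type label -> what to offer (step 3).
# The labels are assumptions; the offers paraphrase the prompts above.
FOLLOW_UPS = {
    "contract": "highlight key sections or add review notes",
    "report": "highlight key sections or add review notes",
    "form": "help fill in the fields",
    "academic paper": "walk through and annotate the key findings",
}


def first_tool(source: Optional[str]) -> str:
    """Hypothetical helper: name the first tool to call (steps 1 and 2)."""
    # Assumption: an empty or whitespace-only argument counts as "no path".
    if source and source.strip():
        return "display_pdf"
    return "list_pdfs"


def follow_up(doc_type: str) -> Optional[str]:
    """Hypothetical helper: return the offer, or None for unlisted types."""
    return FOLLOW_UPS.get(doc_type.strip().lower())


print(first_tool("contract.pdf"))  # display_pdf
print(first_tool(None))            # list_pdfs
print(follow_up("Form"))           # help fill in the fields
```

Returning `None` for an unlisted type is a choice made for this sketch,
since step 3 does not prescribe an offer for other kinds of documents.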

## Supported Sources

- Local files (given by path, or dragged and dropped into your working
  directory)
- arXiv (`arxiv.org/abs/...` links are converted to the PDF URL
  automatically)
- Any direct HTTPS PDF URL (use the PDF link, not a landing page)
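
As a rough illustration of how these three source types could be told
apart, here is a minimal sketch, not the viewer's actual code. The helper
`resolve_source` is hypothetical. It swaps `/abs/` for `/pdf/` in arXiv
links, rejects other URLs without HTTPS, and treats anything else
without `://` as a local path.

```python
import re

# Matches arXiv abstract links, with or without a scheme or "www.",
# and captures the paper identifier (query strings and fragments dropped).
ARXIV_ABS = re.compile(
    r"^(?:https?://)?(?:www\.)?arxiv\.org/abs/([^?#]+?)/?(?:[?#].*)?$"
)


def resolve_source(source: str) -> tuple[str, str]:
    """Hypothetical helper: return (kind, location) for a user argument."""
    source = source.strip()

    match = ARXIV_ABS.match(source)
    if match:
        # arXiv serves the PDF for /abs/<id> at /pdf/<id>.
        return "arxiv", f"https://arxiv.org/pdf/{match.group(1)}"

    if source.lower().startswith("https://"):
        # Passed through unchanged; the caller must supply the PDF link.
        return "url", source

    if "://" in source:
        # The supported sources above list only HTTPS URLs.
        raise ValueError(f"unsupported URL scheme: {source}")

    # This helper treats anything else as a local file path.
    return "local", source


print(resolve_source("arxiv.org/abs/1706.03762"))
# ('arxiv', 'https://arxiv.org/pdf/1706.03762')
```

A check on the URL text alone cannot tell a PDF link from a landing page,
so the sketch passes other HTTPS URLs through as given.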

## When NOT to use this

If the user only wants a summary or the extracted text, **do not** open
the viewer. Use Claude's native Read tool on the PDF path instead.
The viewer is for interactive, visual workflows.
