---
description: Place a signature or initials image on a PDF
argument-hint: "[path-or-url] [signature-image-path]"
---

> If you need to check which tools are connected, see [CONNECTORS.md](../CONNECTORS.md).

# Sign PDF

Add a visual signature or initials to a document using an image
annotation.

> **Disclaimer:** This places your signature **image** on the page. It
> is **not** a certified or cryptographic digital signature. For
> legally binding e-signatures, use a dedicated signing service.

## Workflow

1. **Get the signature image**: ask the user for the local file path
   of a PNG or JPG of their signature or initials. If they don't have
   one, suggest they create one and save it to a known path.

2. **Open the PDF**: call `display_pdf` (or reuse an existing
   `viewUUID`). Check the returned `formFields` for signature-type
   fields, which include the page and bounding-box coordinates.

3. **Locate the target**: if there's a signature field, use its
   coordinates. Otherwise ask: "Which page, and where on the page?
   (e.g., bottom-right of page 3)"

4. **Place it**: `interact` → `add_annotations`:
   ```json
   {"action": "add_annotations", "annotations": [
     {"id": "sig1", "type": "image", "page": 3,
      "imageUrl": "/path/to/signature.png",
      "x": 400, "y": 700, "width": 150}
   ]}
   ```
   Width and height are auto-detected from the image if omitted.

5. **Verify**: call `get_screenshot` for that page and show the result
   to the user. If the position is off, adjust it via
   `update_annotations`.

6. **Initials on every page**: if the user wants each page initialed,
   batch one `image` annotation per page in a single `add_annotations`
   call.
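
The batch in step 6 can be sketched as one payload with an annotation
per page. This assumes pages are numbered from 1, each annotation needs
its own `id`, and all pages share one size. The `initials_payload`
helper, the `initials-N` ids, the file path, and the coordinates are
hypothetical.

```python
import json


def initials_payload(page_count, image_url, x, y, width):
    """Hypothetical helper: one image annotation for each page."""
    return {
        "action": "add_annotations",
        "annotations": [
            {
                # Assumption: ids must be distinct, so include the page.
                "id": f"initials-{page}",
                "type": "image",
                "page": page,
                "imageUrl": image_url,
                "x": x,
                "y": y,
                "width": width,
            }
            # Assumption: page numbers start at 1.
            for page in range(1, page_count + 1)
        ],
    }


# Hypothetical three-page document and initials position.
batch = initials_payload(3, "/path/to/initials.png", 520, 730, 50)
print(json.dumps(batch, indent=2))
```

Distinct ids should let you move the initials on a single page later
without touching the others.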

## Tips

- `imageUrl` accepts local file paths or HTTPS URLs (no `data:` URIs)
- Users can also drag and drop the signature image directly onto the
  viewer
- The coordinate origin is the page's top-left corner; a typical
  bottom-right signature on US Letter is around `x: 400, y: 700`
- Pair with `/pdf-viewer:fill-form` for complete form workflows
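
The `imageUrl` rule can be checked before placing the annotation. A
minimal sketch, assuming that any scheme other than HTTPS (including
plain HTTP) is unsupported; `is_supported_image_url` is a hypothetical
helper, not part of the viewer.

```python
from urllib.parse import urlparse


def is_supported_image_url(value):
    """Hypothetical check: accept local paths and HTTPS URLs only."""
    if not value:
        return False
    scheme = urlparse(value).scheme  # lowercased by urlparse
    if scheme == "https":
        return True
    # No scheme means a plain path; a one-letter scheme is treated as a
    # Windows drive such as "C:". Assumption: all else is unsupported.
    return len(scheme) <= 1


print(is_supported_image_url("/path/to/signature.png"))      # True
print(is_supported_image_url("data:image/png;base64,AAAA"))  # False
```

This looks only at the form of the string; it does not confirm that the
file exists or is a PNG or JPG.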
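
The bottom-right position can be derived from the page size instead of
guessed. A minimal sketch, assuming coordinates are PDF points (US
Letter is 612 x 792) and `x`/`y` mark the image's top-left corner. The
`bottom_right` helper is hypothetical, and the 62-point margin and
30-point height are illustrative values picked to reproduce the
US Letter figures in the tips.

```python
def bottom_right(page_w, page_h, width, height, margin):
    """Hypothetical helper: top-left corner of a bottom-right image."""
    # Assumption: points as units, origin top-left, y grows downward.
    x = page_w - margin - width   # keep `margin` free on the right
    y = page_h - margin - height  # keep `margin` free at the bottom
    return x, y


# Illustrative 150 x 30 signature with a 62-point margin.
print(bottom_right(612, 792, 150, 30, 62))  # US Letter: (400, 700)
print(bottom_right(595, 842, 150, 30, 62))  # A4, rounded: (383, 750)
```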
